---
name: xlsx
description: "Comprehensive spreadsheet creation, editing, and analysis with support for formulas, formatting, data analysis, and visualization. Use when Claude needs to work with spreadsheets (.xlsx, .xlsm, .csv, .tsv, etc.) for: (1) Creating new spreadsheets with formulas and formatting, (2) Reading or analyzing data, (3) Modifying existing spreadsheets while preserving formulas, (4) Data analysis and visualization in spreadsheets, or (5) Recalculating formulas"
license: Proprietary. LICENSE.txt has complete terms
---

# Requirements for Outputs

## All Excel files

### Zero Formula Errors
- Every Excel model MUST be delivered with ZERO formula errors (#REF!, #DIV/0!, #VALUE!, #N/A, #NAME?)

### Preserve Existing Templates (when updating templates)
- Study and EXACTLY match existing format, style, and conventions when modifying files
- Never impose standardized formatting on files with established patterns
- Existing template conventions ALWAYS override these guidelines

## Financial models

### Color Coding Standards
Apply these conventions unless the user or an existing template specifies otherwise.

#### Industry-Standard Color Conventions
- **Blue text (RGB: 0,0,255)**: Hardcoded inputs, and numbers users will change for scenarios
- **Black text (RGB: 0,0,0)**: ALL formulas and calculations
- **Green text (RGB: 0,128,0)**: Links pulling from other worksheets within same workbook
- **Red text (RGB: 255,0,0)**: External links to other files
- **Yellow background (RGB: 255,255,0)**: Key assumptions needing attention or cells that need to be updated
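
A minimal sketch of applying these colors with openpyxl. The `font_color` helper, the `Inputs` sheet, and the cell values are hypothetical. Classifying a cell from its formula text is a heuristic assumption, meant for numeric and formula cells rather than labels.

```python
from openpyxl import Workbook
from openpyxl.styles import Font, PatternFill

# Hex equivalents of the RGB conventions
BLUE, BLACK, GREEN, RED, YELLOW = '0000FF', '000000', '008000', 'FF0000', 'FFFF00'

def font_color(value):
    """Hypothetical helper: choose a font color from the cell content."""
    if not (isinstance(value, str) and value.startswith('=')):
        return BLUE   # Hardcoded input
    if '[' in value and '!' in value:
        return RED    # Assumed external link, e.g. =[1]Sheet1!A1
    if '!' in value:
        return GREEN  # Link to another sheet in this workbook
    return BLACK      # Formula on the same sheet

wb = Workbook()
ws = wb.active
wb.create_sheet('Inputs')['B2'] = 100  # Placeholder value

ws['B1'] = 0.05          # Input
ws['B2'] = '=Inputs!B2'  # Cross-sheet link
ws['B3'] = '=B2*(1+B1)'  # Calculation

for address in ('B1', 'B2', 'B3'):
    ws[address].font = Font(color=font_color(ws[address].value))

# Flag a key assumption
ws['B1'].fill = PatternFill('solid', start_color=YELLOW)
```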

### Number Formatting Standards

#### Required Format Rules
- **Years**: Format as text strings (e.g., "2024" not "2,024")
- **Currency**: Use $#,##0 format; ALWAYS specify units in headers ("Revenue ($mm)")
- **Zeros**: Use number formatting to display all zeros as "-", including percentages (e.g., "$#,##0;($#,##0);-")
- **Percentages**: Default to 0.0% format (one decimal)
- **Multiples**: Format as 0.0x for valuation multiples (EV/EBITDA, P/E)
- **Negative numbers**: Use parentheses, (123), rather than a minus sign, -123
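
One way to express these rules as openpyxl number formats. The `FORMATS` names, column layout, and figures are placeholders. Each numeric format uses Excel's `positive;negative;zero` sections.

```python
from openpyxl import Workbook

# Hypothetical format names; sections are positive;negative;zero
FORMATS = {
    'year': '@',                        # Text
    'currency': '$#,##0;($#,##0);-',
    'percent': '0.0%;(0.0%);-',
    'multiple': '0.0"x";(0.0"x");-',    # Quote the literal x
}

wb = Workbook()
ws = wb.active
ws.append(['Year', 'Revenue ($mm)', 'Margin', 'EV/EBITDA'])
ws.append(['2024', 1200, 0.153, 11.5])  # Placeholder figures
ws.append(['2025', -50, 0, 9.0])

columns = {'A': 'year', 'B': 'currency', 'C': 'percent', 'D': 'multiple'}
for column, kind in columns.items():
    for cell in ws[column][1:]:  # Skip the header row
        cell.number_format = FORMATS[kind]
```

Number formats change only the display, so the underlying values stay numeric and usable in formulas.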

### Formula Construction Rules

#### Assumptions Placement
- Place ALL assumptions (growth rates, margins, multiples, etc.) in separate assumption cells
- Use cell references instead of hardcoded values in formulas
- Example: Use =B5*(1+$B$6) instead of =B5*1.05
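
A small sketch of the same pattern across several periods, assuming a base value in `B5` and a growth rate in `B6`. The labels, values, and four-period horizon are illustrative.

```python
from openpyxl import Workbook
from openpyxl.utils import get_column_letter

wb = Workbook()
ws = wb.active
ws['A5'], ws['B5'] = 'Revenue ($mm)', 100  # Placeholder base value
ws['A6'], ws['B6'] = 'Growth rate', 0.05   # Placeholder assumption cell

# Columns C..F: the prior-period reference moves, $B$6 stays fixed
for column in range(3, 7):
    previous = get_column_letter(column - 1)
    ws.cell(row=5, column=column, value=f'={previous}5*(1+$B$6)')
```

Changing `B6` then updates every projected period on recalculation.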

#### Formula Error Prevention
- Verify all cell references are correct
- Check for off-by-one errors in ranges
- Ensure consistent formulas across all projection periods
- Test with edge cases (zero values, negative numbers)
- Verify no unintended circular references
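
The consistency check can be partly automated. This sketch uses openpyxl's `Translator` to shift the first formula in a row across a range and reports the cells that differ. The `inconsistent_cells` helper and the sample row are hypothetical, and the first cell is assumed to be correct.

```python
from openpyxl import Workbook
from openpyxl.formula.translate import Translator

def inconsistent_cells(ws, cell_range):
    """Hypothetical helper: list cells that differ from the first formula filled right."""
    first, *rest = ws[cell_range][0]  # Assumes a single-row range
    translator = Translator(first.value, origin=first.coordinate)
    return [cell.coordinate for cell in rest
            if cell.value != translator.translate_formula(cell.coordinate)]

wb = Workbook()
ws = wb.active
ws['C5'] = '=B5*(1+$B$6)'
ws['D5'] = '=C5*(1+$B$6)'
ws['E5'] = '=D5*1.05'      # Hardcoded rate breaks the pattern
ws['F5'] = '=E5*(1+$B$6)'

mismatches = inconsistent_cells(ws, 'C5:F5')  # ['E5']
```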

#### Documentation Requirements for Hardcodes
- Document each hardcoded value in a cell comment, or in an adjacent cell if the value is at the end of a table. Format: "Source: [System/Document], [Date], [Specific Reference], [URL if applicable]"
- Examples:
  - "Source: Company 10-K, FY2024, Page 45, Revenue Note, [SEC EDGAR URL]"
  - "Source: Company 10-Q, Q2 2025, Exhibit 99.1, [SEC EDGAR URL]"
  - "Source: Bloomberg Terminal, 8/15/2025, AAPL US Equity"
  - "Source: FactSet, 8/20/2025, Consensus Estimates Screen"
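
A minimal sketch showing both placements with openpyxl. The `source_note` helper, the cell addresses, the value, and the `Analyst` author name are assumptions for illustration.

```python
from openpyxl import Workbook
from openpyxl.comments import Comment

def source_note(system, date, reference, url=None):
    """Hypothetical helper: build a note in the required source format."""
    parts = [system, date, reference] + ([url] if url else [])
    return 'Source: ' + ', '.join(parts)

wb = Workbook()
ws = wb.active
ws['B2'] = 1200  # Placeholder hardcoded value

note = source_note('FactSet', '8/20/2025', 'Consensus Estimates Screen')
ws['B2'].comment = Comment(note, 'Analyst')  # Option 1: cell comment
ws['C2'] = note                              # Option 2: adjacent cell
```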

# XLSX creation, editing, and analysis

## Overview

A user may ask you to create, edit, or analyze the contents of an .xlsx file. You have different tools and workflows available for different tasks.

## Important Requirements

**LibreOffice Required for Formula Recalculation**: You can assume LibreOffice is installed. The `recalc.py` script uses it to recalculate formula values and configures it automatically on first run.

## Reading and analyzing data

### Data analysis with pandas
For data analysis, visualization, and basic operations, use **pandas**:

```python
import pandas as pd

# Read Excel
df = pd.read_excel('file.xlsx')  # Default: first sheet
all_sheets = pd.read_excel('file.xlsx', sheet_name=None)  # All sheets as dict

# Analyze
df.head()      # Preview data
df.info()      # Column info
df.describe()  # Statistics

# Write Excel
df.to_excel('output.xlsx', index=False)
```

## Excel File Workflows

## CRITICAL: Use Formulas, Not Hardcoded Values

**Always use Excel formulas instead of calculating values in Python and hardcoding them.** This ensures the spreadsheet remains dynamic and updateable.

### ❌ WRONG - Hardcoding Calculated Values
```python
# Bad: Calculating in Python and hardcoding result
total = df['Sales'].sum()
sheet['B10'] = total  # Hardcodes 5000

# Bad: Computing growth rate in Python
growth = (df.iloc[-1]['Revenue'] - df.iloc[0]['Revenue']) / df.iloc[0]['Revenue']
sheet['C5'] = growth  # Hardcodes 0.15

# Bad: Python calculation for average
avg = sum(values) / len(values)
sheet['D20'] = avg  # Hardcodes 42.5
```

### ✅ CORRECT - Using Excel Formulas
```python
# Good: Let Excel calculate the sum
sheet['B10'] = '=SUM(B2:B9)'

# Good: Growth rate as Excel formula
sheet['C5'] = '=(C4-C2)/C2'

# Good: Average using Excel function
sheet['D20'] = '=AVERAGE(D2:D19)'
```

This applies to ALL calculations - totals, percentages, ratios, differences, etc. The spreadsheet should be able to recalculate when source data changes.

## Common Workflow
1. **Choose tool**: pandas for data, openpyxl for formulas/formatting
2. **Create/Load**: Create new workbook or load existing file
3. **Modify**: Add/edit data, formulas, and formatting
4. **Save**: Write to file
5. **Recalculate formulas (MANDATORY IF USING FORMULAS)**: Use the recalc.py script
   ```bash
   python recalc.py output.xlsx
   ```
6. **Verify and fix any errors**: 
   - The script returns JSON with error details
   - If `status` is `errors_found`, check `error_summary` for specific error types and locations
   - Fix the identified errors and recalculate again
   - Common errors to fix:
     - `#REF!`: Invalid cell references
     - `#DIV/0!`: Division by zero
     - `#VALUE!`: Wrong data type in formula
     - `#N/A`: Value not available, typically a lookup with no match
     - `#NAME?`: Unrecognized function or defined name
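
Steps 5 and 6 can be driven from Python. The `recalc` wrapper is hypothetical; it assumes the script prints its JSON report to stdout and exits with status 0.

```python
import json
import subprocess
import sys

def recalc(path, timeout=30, script='recalc.py'):
    """Hypothetical wrapper: run the recalculation script and parse its report."""
    result = subprocess.run(
        [sys.executable, script, path, str(timeout)],
        capture_output=True, text=True,
        check=True,  # Raise if the script exits with a non-zero status
    )
    return json.loads(result.stdout)  # Assumes the JSON report goes to stdout
```

Call `recalc('output.xlsx')` after each save and repeat the fix-and-recalculate loop while `status` is `errors_found`.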

### Creating new Excel files

```python
# Using openpyxl for formulas and formatting
from openpyxl import Workbook
from openpyxl.styles import Font, PatternFill, Alignment

wb = Workbook()
sheet = wb.active

# Add data
sheet['A1'] = 'Hello'
sheet['B1'] = 'World'
sheet.append(['Row', 'of', 'data'])

# Add formula
sheet['B2'] = '=SUM(A1:A10)'

# Formatting
sheet['A1'].font = Font(bold=True, color='FF0000')
sheet['A1'].fill = PatternFill('solid', start_color='FFFF00')
sheet['A1'].alignment = Alignment(horizontal='center')

# Column width
sheet.column_dimensions['A'].width = 20

wb.save('output.xlsx')
```

### Editing existing Excel files

```python
# Using openpyxl to preserve formulas and formatting
from openpyxl import load_workbook

# Load existing file
wb = load_workbook('existing.xlsx')
sheet = wb.active  # or wb['SheetName'] for specific sheet

# Working with multiple sheets
for sheet_name in wb.sheetnames:
    sheet = wb[sheet_name]
    print(f"Sheet: {sheet_name}")

# Modify cells
sheet['A1'] = 'New Value'
sheet.insert_rows(2)  # Insert row at position 2
sheet.delete_cols(3)  # Delete column 3

# Add new sheet
new_sheet = wb.create_sheet('NewSheet')
new_sheet['A1'] = 'Data'

wb.save('modified.xlsx')
```
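
openpyxl moves cells when rows or columns are inserted or deleted, but it does not rewrite formulas that refer to them. A minimal sketch of the effect, using placeholder values:

```python
from openpyxl import Workbook

wb = Workbook()
ws = wb.active
for value in (10, 20, 30):  # Placeholder values in A1:A3
    ws.append([value])
ws['A4'] = '=SUM(A1:A3)'

ws.insert_rows(2)  # The total moves from A4 to A5
ws['A2'] = 15

stale = ws['A5'].value    # '=SUM(A1:A3)', which now misses the 30 in A4
ws['A5'] = '=SUM(A1:A4)'  # Rewrite the range by hand
```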

## Recalculating formulas

Excel files created or modified by openpyxl contain formulas as strings but not calculated values. Use the provided `recalc.py` script to recalculate formulas:

```bash
python recalc.py <excel_file> [timeout_seconds]
```

Example:
```bash
python recalc.py output.xlsx 30
```

The script:
- Automatically sets up a LibreOffice macro on first run
- Recalculates all formulas in all sheets
- Scans ALL cells for Excel errors (#REF!, #DIV/0!, etc.)
- Returns JSON with detailed error locations and counts
- Works on both Linux and macOS
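
To illustrate what the error scan involves, here is a sketch that reads cached values and groups error cells by type. It is not the source of `recalc.py`; `scan_errors` is hypothetical, and it assumes the workbook has already been recalculated.

```python
from io import BytesIO
from openpyxl import Workbook, load_workbook

ERRORS = {'#REF!', '#DIV/0!', '#VALUE!', '#N/A', '#NAME?'}

def scan_errors(source):
    """Hypothetical helper: map each error type to the cells that contain it."""
    found = {}
    for ws in load_workbook(source, data_only=True).worksheets:
        for row in ws.iter_rows():
            for cell in row:
                if isinstance(cell.value, str) and cell.value in ERRORS:
                    found.setdefault(cell.value, []).append(f'{ws.title}!{cell.coordinate}')
    return found

# Simulate a recalculated workbook by storing an error value directly
wb = Workbook()
wb.active.title = 'Sheet1'
wb.active['A1'] = 1
wb.active['B5'] = '#REF!'
buffer = BytesIO()
wb.save(buffer)

errors = scan_errors(BytesIO(buffer.getvalue()))  # {'#REF!': ['Sheet1!B5']}
```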

## Formula Verification Checklist

Quick checks to ensure formulas work correctly:

### Essential Verification
- [ ] **Test 2-3 sample references**: Verify they pull correct values before building the full model
- [ ] **Column mapping**: Confirm column numbers map to the right Excel letters (e.g., column 64 = BL, not BK)
- [ ] **Row offset**: Excel rows are 1-indexed while DataFrame rows are 0-indexed (DataFrame row 5 = Excel row 6 with no header, or row 7 with one header row)
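
Both offsets are easier to get right in one place. The `excel_address` helper is hypothetical and assumes the table starts in column A directly below `header_rows` header rows.

```python
from openpyxl.utils import column_index_from_string, get_column_letter

def excel_address(row_pos, col_pos, header_rows=1):
    """Hypothetical helper: convert 0-based DataFrame positions to an Excel address."""
    return f'{get_column_letter(col_pos + 1)}{row_pos + 1 + header_rows}'

letter = get_column_letter(64)                    # 'BL'
index = column_index_from_string('BL')            # 64
with_header = excel_address(5, 63)                # 'BL7'
no_header = excel_address(5, 63, header_rows=0)   # 'BL6'
```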

### Common Pitfalls
- [ ] **NaN handling**: Check for null values with `pd.notna()`
- [ ] **Far-right columns**: Fiscal-year (FY) data often sits in columns 50+
- [ ] **Multiple matches**: Search all occurrences, not just the first
- [ ] **Division by zero**: Check denominators before using `/` in formulas (#DIV/0!)
- [ ] **Wrong references**: Verify all cell references point to intended cells (#REF!)
- [ ] **Cross-sheet references**: Use the correct format (Sheet1!A1) and quote sheet names that contain spaces ('My Sheet'!A1)
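
A short sketch covering the division and cross-sheet pitfalls together. The sheet names, cells, and values are hypothetical, and returning 0 for a zero denominator is an assumption that may not suit every model.

```python
from openpyxl import Workbook
from openpyxl.utils import quote_sheetname

wb = Workbook()
summary = wb.active
summary.title = 'Summary'
source = wb.create_sheet('Income Statement')  # Hypothetical sheet name
source['B2'], source['B3'] = 0, 25            # Placeholder revenue and income

# Names containing spaces must be quoted in references
sheet_ref = quote_sheetname(source.title)
revenue, income = f'{sheet_ref}!B2', f'{sheet_ref}!B3'

# Test the denominator first so the cell does not show #DIV/0!
summary['B2'] = f'=IF({revenue}=0,0,{income}/{revenue})'
```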

### Formula Testing Strategy
- [ ] **Start small**: Test formulas on 2-3 cells before applying broadly
- [ ] **Verify dependencies**: Check all cells referenced in formulas exist
- [ ] **Test edge cases**: Include zero, negative, and very large values
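
One possible approach is a scratch sheet with one row per edge case. The inputs and the growth formula under test are illustrative assumptions.

```python
from openpyxl import Workbook

# Hypothetical (prior, current) pairs: normal, zero, negative, very large
cases = [(80, 100), (0, 50), (-40, 20), (1e12, 1)]

wb = Workbook()
ws = wb.active
ws.append(['Prior', 'Current', 'Growth'])
for row, (prior, current) in enumerate(cases, start=2):
    # ABS keeps the sign meaningful when the prior value is negative
    ws.append([prior, current, f'=IF(A{row}=0,0,(B{row}-A{row})/ABS(A{row}))'])
```

Save the scratch workbook, run `recalc.py` on it, and inspect the results before copying the formula into the model.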

### Interpreting recalc.py Output
The script returns JSON with error details:
```json
{
  "status": "success",           // or "errors_found"
  "total_errors": 0,              // Total error count
  "total_formulas": 42,           // Number of formulas in file
  "error_summary": {              // Only present if errors found
    "#REF!": {
      "count": 2,
      "locations": ["Sheet1!B5", "Sheet1!C10"]
    }
  }
}
```
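
A minimal sketch for turning the report into a list of cells to fix. The `error_locations` helper is hypothetical and assumes only the documented fields.

```python
import json

def error_locations(raw):
    """Hypothetical helper: flatten the report into (error, location) pairs."""
    summary = json.loads(raw).get('error_summary', {})  # Absent when there are no errors
    return [(error, location)
            for error, details in summary.items()
            for location in details['locations']]

raw = '''{"status": "errors_found", "total_errors": 2, "total_formulas": 42,
          "error_summary": {"#REF!": {"count": 2,
                                      "locations": ["Sheet1!B5", "Sheet1!C10"]}}}'''
to_fix = error_locations(raw)  # [('#REF!', 'Sheet1!B5'), ('#REF!', 'Sheet1!C10')]
```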

## Best Practices

### Library Selection
- **pandas**: Best for data analysis, bulk operations, and simple data export
- **openpyxl**: Best for complex formatting, formulas, and Excel-specific features
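
The two libraries can also be combined: pandas writes the bulk data, then openpyxl adds formulas and formatting to the same sheet. The data and the `Sales` sheet name are placeholders, and the in-memory buffer stands in for a file path.

```python
from io import BytesIO
import pandas as pd
from openpyxl.styles import Font

df = pd.DataFrame({'Region': ['North', 'South'], 'Sales': [300, 200]})  # Placeholder data
last_row = len(df) + 1  # One header row precedes the data

buffer = BytesIO()
with pd.ExcelWriter(buffer, engine='openpyxl') as writer:
    df.to_excel(writer, sheet_name='Sales', index=False)
    ws = writer.sheets['Sales']  # Underlying openpyxl worksheet
    ws[f'A{last_row + 1}'] = 'Total'
    ws[f'B{last_row + 1}'] = f'=SUM(B2:B{last_row})'
    ws[f'A{last_row + 1}'].font = Font(bold=True)
```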

### Working with openpyxl
- Cell indices are 1-based (row=1, column=1 refers to cell A1)
- Use `data_only=True` to read the values cached at the last calculation: `load_workbook('file.xlsx', data_only=True)`. Formula cells that were never calculated read as `None`
- **Warning**: If a workbook is opened with `data_only=True` and saved, its formulas are replaced with values and permanently lost
- For large files: Use `read_only=True` for reading or `write_only=True` for writing
- Formulas are preserved but not evaluated; use `recalc.py` to update values
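
A quick sketch of why recalculation matters, using placeholder values and an in-memory buffer instead of a file: a workbook fresh from openpyxl holds the formula but no cached result.

```python
from io import BytesIO
from openpyxl import Workbook, load_workbook

wb = Workbook()
ws = wb.active
ws['A1'], ws['A2'], ws['A3'] = 1, 2, '=A1+A2'  # Placeholder values

buffer = BytesIO()
wb.save(buffer)
data = buffer.getvalue()

formula = load_workbook(BytesIO(data)).active['A3'].value                 # '=A1+A2'
cached = load_workbook(BytesIO(data), data_only=True).active['A3'].value  # None
```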

### Working with pandas
- Specify data types to avoid inference issues: `pd.read_excel('file.xlsx', dtype={'id': str})`
- For large files, read specific columns: `pd.read_excel('file.xlsx', usecols=['A', 'C', 'E'])`
- Handle dates properly: `pd.read_excel('file.xlsx', parse_dates=['date_column'])`
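
These options can be combined in one call. The column names and data are hypothetical, and the in-memory buffer stands in for a file path.

```python
from io import BytesIO
import pandas as pd

# Placeholder data: text IDs with leading zeros and dates stored as text
df = pd.DataFrame({'id': ['001', '002'],
                   'notes': ['a', 'b'],
                   'date': ['2025-01-31', '2025-02-28']})
buffer = BytesIO()
df.to_excel(buffer, index=False, engine='openpyxl')
data = buffer.getvalue()

options = {'dtype': {'id': str}, 'parse_dates': ['date']}  # Keep leading zeros, parse dates
by_letter = pd.read_excel(BytesIO(data), usecols='A,C', **options)         # String: Excel letters
by_name = pd.read_excel(BytesIO(data), usecols=['id', 'date'], **options)  # List: header names
```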

## Code Style Guidelines
**IMPORTANT**: When generating Python code for Excel operations:
- Write minimal, concise Python code without unnecessary comments
- Avoid verbose variable names and redundant operations
- Avoid unnecessary print statements

**For Excel files themselves**:
- Add comments to cells with complex formulas or important assumptions
- Document data sources for hardcoded values
- Include notes for key calculations and model sections