# Excel Agent Setup

This folder contains an Excel-specialized agent that uses the xlsx skill to work with spreadsheets.

## Prerequisites

The agent's environment consists of:

- Python 3.13.5
- LibreOffice (for formula recalculation)
- Python virtual environment with required packages

## Python Environment

The virtual environment in `.venv` includes the following packages:

- `openpyxl` - For creating and editing Excel files with formulas and formatting
- `pandas` - For data analysis and manipulation
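
As a quick illustration of the `pandas` side, here is a minimal sketch that totals spending per category. The `Category` and `Amount` columns, the sample rows, and the `totals_by_category` helper are hypothetical; check the real headers in `Budget_Tracker.csv` before pointing it at that file.

```python
import io

import pandas as pd

# Hypothetical data: the real CSV files may use different columns.
SAMPLE_CSV = """Category,Amount
Rent,1200
Food,150
Food,90
"""


def totals_by_category(source):
    """Hypothetical helper: sum the Amount column for each Category."""
    df = pd.read_csv(source)  # accepts a file path or a file-like object
    return df.groupby("Category")["Amount"].sum().to_dict()


print(totals_by_category(io.StringIO(SAMPLE_CSV)))
```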

### Activating the Virtual Environment

To use the Python environment, activate it first:

```bash
# From the agent folder
source .venv/bin/activate
```

To deactivate:

```bash
deactivate
```
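
To confirm which environment a script is running in, a minimal sketch like this should be enough. It assumes you run it from the agent folder so that `.venv` resolves correctly; the `in_virtualenv` and `using_env` helpers are hypothetical names.

```python
import sys
from pathlib import Path


def in_virtualenv() -> bool:
    """Hypothetical helper: inside a venv, sys.prefix differs from sys.base_prefix."""
    return sys.prefix != sys.base_prefix


def using_env(env_dir: str = ".venv") -> bool:
    """Hypothetical helper: True if the running interpreter belongs to env_dir."""
    # Assumption: a relative env_dir is resolved from the agent folder.
    return in_virtualenv() and Path(sys.prefix).resolve() == Path(env_dir).resolve()


print("Using .venv:", using_env())
```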

### Installing Dependencies

If you need to reinstall dependencies:

```bash
source .venv/bin/activate
pip install -r requirements.txt
```

## Using the xlsx Skill

The agent has access to the xlsx skill in `.claude/skills/xlsx/`. The skill supports:

- Creating new spreadsheets with formulas and formatting
- Reading and analyzing spreadsheet data
- Modifying existing spreadsheets while preserving formulas
- Analyzing and visualizing data
- Recalculating formulas with LibreOffice
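
To show what creating a spreadsheet and editing it without losing formulas can look like, here is a minimal `openpyxl` sketch. It is not the skill's own code: the `Budget` sheet, its rows, and the `create_budget` and `update_amount` helpers are hypothetical.

```python
from openpyxl import Workbook, load_workbook
from openpyxl.styles import Font


def create_budget(path):
    """Hypothetical helper: write a small sheet with a formula and a bold header."""
    wb = Workbook()
    ws = wb.active
    ws.title = "Budget"  # hypothetical sheet name
    ws.append(["Category", "Amount"])
    ws.append(["Rent", 1200])
    ws.append(["Food", 240])
    ws.append(["Total", "=SUM(B2:B3)"])  # strings starting with "=" are stored as formulas
    for cell in ws[1]:
        cell.font = Font(bold=True)
    wb.save(path)


def update_amount(path, cell, value):
    """Hypothetical helper: change one cell and keep the formulas intact."""
    # The default data_only=False loads formulas rather than cached values.
    wb = load_workbook(path)
    wb["Budget"][cell] = value
    wb.save(path)
```

After `create_budget("example.xlsx")` and `update_amount("example.xlsx", "B2", 1300)`, cell `B4` still holds `=SUM(B2:B3)`. `openpyxl` does not evaluate formulas, so the cell has no computed value until the workbook is recalculated.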

## Formula Recalculation

The xlsx skill includes a `recalc.py` script that uses LibreOffice to recalculate formulas:

```bash
source .venv/bin/activate
python .claude/skills/xlsx/recalc.py <excel_file> [timeout_seconds]
```

Example:
```bash
python .claude/skills/xlsx/recalc.py Budget_Tracker.csv 30
```
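
The usage line asks for an Excel file, while the sample data ships as CSV. One way to convert it is this minimal sketch, assuming the CSV is UTF-8 and comma-separated; the `parse_cell` and `csv_to_xlsx` helpers are hypothetical.

```python
import csv
from pathlib import Path

from openpyxl import Workbook


def parse_cell(text):
    """Hypothetical helper: turn numeric text into a number, else keep the string."""
    # Note: values such as "007" lose their leading zeros.
    for convert in (int, float):
        try:
            return convert(text)
        except ValueError:
            pass
    return text


def csv_to_xlsx(csv_path):
    """Hypothetical helper: write an .xlsx copy next to the CSV and return its path."""
    csv_path = Path(csv_path)
    wb = Workbook()
    ws = wb.active
    # Assumption: UTF-8, comma-separated input.
    with csv_path.open(newline="", encoding="utf-8") as f:
        for row in csv.reader(f):
            # Text starting with "=" is stored by openpyxl as a formula.
            ws.append([parse_cell(text) for text in row])
    out_path = csv_path.with_suffix(".xlsx")
    wb.save(out_path)
    return out_path
```

Calling `csv_to_xlsx("Budget_Tracker.csv")` from the agent folder writes `Budget_Tracker.xlsx`, which can then be passed to `recalc.py`.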

The script will:

- Automatically configure LibreOffice on first run
- Recalculate all formulas
- Check for errors (`#REF!`, `#DIV/0!`, etc.)
- Return JSON with error details
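
To use that JSON from another script, a minimal wrapper could look like this. It assumes `recalc.py` prints only the JSON report to stdout and exits with status 0 on success; the `recalc` helper is hypothetical and makes no assumption about the report's fields.

```python
import json
import subprocess
import sys

RECALC_SCRIPT = ".claude/skills/xlsx/recalc.py"  # relative to the agent folder


def recalc(excel_file, timeout_seconds=30, script=RECALC_SCRIPT):
    """Hypothetical helper: run recalc.py and return its parsed JSON report."""
    result = subprocess.run(
        # sys.executable reuses the current interpreter, i.e. the active venv.
        [sys.executable, str(script), str(excel_file), str(timeout_seconds)],
        capture_output=True,
        text=True,
        check=True,  # raise CalledProcessError on a non-zero exit status
    )
    # Assumption: stdout contains only the JSON report.
    return json.loads(result.stdout)
```

For example, `print(json.dumps(recalc("example.xlsx"), indent=2))` prints the report for a hypothetical `example.xlsx`, which is an easy way to see which fields the script returns.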

## Files in this Folder

- `CLAUDE.MD` - Instructions for the Excel Agent
- `budget_tracker_template.py` - Python template for budget tracking
- `Budget_Tracker.csv` - Sample budget data
- `Income_Tracker.csv` - Sample income data
- `.venv/` - Python virtual environment
- `requirements.txt` - Python dependencies
- `.claude/skills/xlsx/` - xlsx skill files

## Testing the Setup

To verify the setup, activate the virtual environment, confirm that `openpyxl` and `pandas` are installed, and run `recalc.py` on a workbook that contains formulas.
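
A minimal smoke check of the prerequisites is sketched here. It assumes you run it from the agent folder and that LibreOffice is on your `PATH` as `soffice` or `libreoffice` (it may not be, for example on macOS); the `check_setup` helper is hypothetical.

```python
import importlib.util
import shutil
import sys
from pathlib import Path


def check_setup(root="."):
    """Hypothetical helper: map each prerequisite to True (found) or False (missing)."""
    root = Path(root)
    return {
        "Python 3.13": sys.version_info[:2] == (3, 13),
        # find_spec locates a package without importing it.
        "openpyxl": importlib.util.find_spec("openpyxl") is not None,
        "pandas": importlib.util.find_spec("pandas") is not None,
        # Assumption: LibreOffice is on PATH under one of these names.
        "LibreOffice": any(shutil.which(name) for name in ("soffice", "libreoffice")),
        "requirements.txt": (root / "requirements.txt").is_file(),
        "recalc.py": (root / ".claude/skills/xlsx/recalc.py").is_file(),
    }


for name, found in check_setup().items():
    print(f"{'OK' if found else 'MISSING':8}{name}")
```

This only confirms that the pieces are present; it does not run a recalculation.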
